# Agents that remember — Memory stores and Dreaming

> Code with Claude 2026 · Workshop W3 · 45 min
>
> **Sample code. Not maintained and not accepting contributions.**

**Arc:** Problem (amnesiac agent) → CMA Memory (live store) → Dreaming
(consolidate past transcripts). "Goldfish to colleague in 45 minutes."

Your agent forgot what you told it thirty seconds ago. We start with a
Claude Managed Agent (CMA) that's visibly amnesiac across sessions, then layer
in memory primitives one at a time: a **memory store** for cross-session
persistence, and the **Dreaming Service** so the agent improves from its own
transcripts. You'll leave knowing exactly which lever to reach for when your
own agent forgets.

---

## 0. Setup

1. Clone the repo and add your API key.

```bash
git clone <this-repo>
cd cwc-workshops/agents-that-remember
cp .env.example .env          # open .env and add your ANTHROPIC_API_KEY
```

2. Wait for your organization to be added to the research preview.

> IMPORTANT: You must be opted into the research preview before running step 3.

3. Run the bootstrap script.

```bash
./scripts/bootstrap.sh
source .bootstrap-vars        # sets PATH, AGENT, ENV, HIST1/2/3
```

The script downloads the preview `ant` CLI to `./ant`, then creates (or
reuses) an **agent**, an **environment**, and three seeded **historical
sessions** in your workspace. It writes the IDs to `.bootstrap-vars`, which
the `source` line loads into your current shell.

4. Open **https://platform.claude.com/** (Console) alongside your terminal —
you'll use both throughout.

> Idempotent: re-running the script skips the CLI download if `./ant` exists
> and reuses agent/env by name; only new history sessions are added. If the
> script fails, the underlying commands are in
> [`scripts/bootstrap.sh`](scripts/bootstrap.sh) — run them one at a time.
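
Every later command relies on `ant`, `jq`, and the variables from
`.bootstrap-vars`, so it can help to confirm they are all present first. A
minimal sketch: `check_setup` is a hypothetical helper (not part of this
repo), and it only checks that the values are non-empty, not that the IDs are
valid.

```bash
# Hypothetical helper: prints each missing tool or empty variable and
# returns non-zero if it found any.
check_setup() {
  local missing=0 name value
  for name in ant jq; do
    command -v "$name" >/dev/null 2>&1 || { echo "missing tool: $name"; missing=1; }
  done
  for name in AGENT ENV HIST1 HIST2 HIST3; do
    eval "value=\${$name:-}"   # indirect lookup that works in bash and zsh
    [ -n "$value" ] || { echo "empty variable: $name"; missing=1; }
  done
  return "$missing"
}
```

Run `check_setup && echo ready` in each terminal you open.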

---

## 1. Problem — the amnesiac baseline

**What this shows:** without a memory store, each session is a silo. Anything
you tell the agent in one session is gone in the next.

### 1a. Session A — tell the agent something new

#### Via CLI

```bash
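# Terminal 1: create the session and print its ID
SES_A=$(ant beta:sessions create --agent "$AGENT" --environment-id "$ENV" \
  --title "Write test (no memory)" --format json | jq -r .id)
echo "SES_A=$SES_A"

# Terminal 2: shell variables don't carry across terminals, so first run
# `source .bootstrap-vars` from this directory and paste the SES_A=... line.
# Then live-tail the agent's responses (SSE stream of events)
ant beta:sessions:events stream --session-id "$SES_A" --max-items -1 --format pretty

# Terminal 1: tell it what you attended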
ant beta:sessions:events send --session-id "$SES_A" \
  --event '{"type":"user.message","content":[{"type":"text","text":"I attended the CMA talk yesterday at noon — I learned that multi-agent orchestration, outcomes, memory are launching, and dreaming is launching to research preview. I took notes and uploaded them to https://example.com/notes/cma."}]}'
```
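
Hand-written event JSON breaks as soon as your message contains an apostrophe
or a double quote. One way around that is to let `jq` do the escaping. A
sketch that reuses the event shape above; `user_message` and `send_text` are
hypothetical helper names.

```bash
# Hypothetical helper: wrap plain text in a user.message event.
# --arg JSON-escapes the text; -c prints compact output; -n reads no input.
user_message() {
  jq -cn --arg text "$1" \
    '{type: "user.message", content: [{type: "text", text: $text}]}'
}

# Hypothetical helper: send_text <session-id> <plain text>
send_text() {
  ant beta:sessions:events send --session-id "$1" --event "$(user_message "$2")"
}
```

For example: `send_text "$SES_A" "I've also flagged the memory talk for follow-up."`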

#### Via Console

1. Navigate to `https://platform.claude.com/workspaces/<workspace>/sessions`
2. Create a session using the agent and env the script created:
   - Title: Write test (no memory)
   - Agent: cwc-agent
   - Env: cwc-env
3. Tell it information about your CwC experience. For example: "I attended the CMA talk yesterday at noon — I learned that multi-agent orchestration, outcomes, memory are launching, and dreaming is launching to research preview. I took notes and uploaded them to https://example.com/notes/cma."

### 1b. Session B — ask about it → agent has no idea

#### Via CLI

```bash
SES_B=$(ant beta:sessions create --agent "$AGENT" --environment-id "$ENV" \
  --title "Recall test (no memory)" --format json | jq -r .id)

ant beta:sessions:events stream --session-id "$SES_B" --max-items -1 --format pretty

ant beta:sessions:events send --session-id "$SES_B" \
  --event '{"type":"user.message","content":[{"type":"text","text":"What features did they announce at the CMA talk? Give me the go link for my notes."}]}'
```
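
If you would rather stay in one terminal, you can run the stream in the
background, send the event, and stop the stream after a fixed wait. A rough
sketch, assuming `stream` keeps running until it is interrupted;
`ask_and_tail` and both sleep durations are hypothetical choices.

```bash
# Hypothetical helper: ask_and_tail <session-id> <event-json> [seconds]
ask_and_tail() {
  local pid
  ant beta:sessions:events stream --session-id "$1" --max-items -1 --format pretty &
  pid=$!
  sleep 1                 # assumption: enough time for the stream to connect
  ant beta:sessions:events send --session-id "$1" --event "$2" >/dev/null
  sleep "${3:-30}"        # assumption: the reply arrives within this window
  kill "$pid" 2>/dev/null || true   # the stream may already have exited
  wait "$pid" 2>/dev/null || true
}
```

The fixed wait is crude: a slow reply gets cut off, so pass a larger third
argument or read the full transcript in Console.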

#### Via Console

1. Navigate to https://platform.claude.com/workspaces/\<workspace\>/sessions
2. Create a session using the agent and env the script created:
- Title: Recall test (no memory)
- Agent: cwc-agent
- Env: cwc-env
3. Ask it a question about the previous sessions e.g.: "What features did they announce at the CMA talk? Give me the go link for my notes."

**Talking point:** sessions are isolated by design — nothing persists. This is
the "goldfish" baseline.

---

## 2. CMA Memory — attach a memory store

**What this shows:** a *memory store* is a persistent filesystem-like store
the agent can read from and write to across sessions. Attaching the same
store to two sessions gives them shared memory.

### 2a. Create the memory store

#### Via CLI

```bash
MEM=$(ant beta:memory-stores create --name "cwc-memory" \
  --description "My CwC attendance and resources" --format json | jq -r .id)
echo "MEM=$MEM"
```

#### Via Console

1. Navigate to `https://platform.claude.com/workspaces/<workspace>/memory-stores`
2. Press **New Memory Store** and fill in:
   - Name: cwc-memory
   - Description: My CwC attendance and resources
3. Search for the name "cwc-memory" (or the ID in `$MEM`, if you used the CLI) to view the store.

### 2b. Repeat §1 with the store attached to both sessions

**What this does:** the `--resource '{"type":"memory_store",...}'` flag mounts
the store into each session's container. Same `$AGENT` and `$ENV` as before —
only the session is new. The resource object also takes optional `prompt` and
`access` fields: `prompt` is injected into the system prompt to steer *how*
the agent uses the store (when to read, what to write, how to organize it).
**This is the lever you'll iterate on.**
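
Since `prompt` is the field you will keep editing, building the resource
object with `jq` avoids re-quoting JSON by hand each time. A minimal sketch
using the same four fields as `MEM_RESOURCE` below; `memory_resource` is a
hypothetical helper name.

```bash
# Hypothetical helper: memory_resource <store-id> <prompt text>
# Prints the JSON object expected by --resource, with the text escaped by jq.
memory_resource() {
  jq -cn --arg id "$1" --arg steer "$2" \
    '{type: "memory_store", memory_store_id: $id, prompt: $steer, access: "read_write"}'
}
```

For example: `MEM_RESOURCE=$(memory_resource "$MEM" "Track sessions I've attended and links I mention.")`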

#### Via CLI

```bash
MEM_RESOURCE='{"type":"memory_store","memory_store_id":"'"$MEM"'","prompt":"Track which CwC sessions I have attended, resource links I mention, and anything I flag to follow up on.","access":"read_write"}'

SES_C=$(ant beta:sessions create --agent "$AGENT" --environment-id "$ENV" \
  --title "Attended — CMA talk (with memory)" \
  --resource "$MEM_RESOURCE" --format json | jq -r .id)

ant beta:sessions:events send --session-id "$SES_C" \
  --event '{"type":"user.message","content":[{"type":"text","text":"I attended the CMA talk yesterday at noon — I learned that multi-agent orchestration, outcomes, memory are launching, and dreaming is launching to research preview. I took notes and uploaded them to https://example.com/notes/cma."}]}'
# wait for the reply (stream it, or open in Console)...

SES_D=$(ant beta:sessions create --agent "$AGENT" --environment-id "$ENV" \
  --title "Recall test (with memory)" \
  --resource "$MEM_RESOURCE" --format json | jq -r .id)

ant beta:sessions:events send --session-id "$SES_D" \
  --event '{"type":"user.message","content":[{"type":"text","text":"What features did they announce at the CMA talk? Give me the go link for my notes."}]}'
```

#### Via Console

1. Navigate to `https://platform.claude.com/workspaces/<workspace>/sessions`
2. Create sessions as before, but additionally attach a memory resource:
   - Memory store: cwc-memory
   - Access: Read & write
   - Instructions: Track which CwC sessions I have attended, resource links I mention, and anything I flag to follow up on.

For Session 1, populate:
- Title: Write test (memory)
- Agent: cwc-agent
- Env: cwc-env
- Resource: Attach memory store as written above

Then tell it information about your CwC experience. For example: "I attended the CMA talk yesterday at noon — I learned that multi-agent orchestration, outcomes, memory are launching, and dreaming is launching to research preview. I took notes and uploaded them to https://example.com/notes/cma."

For Session 2, populate:
- Title: Recall test (no memory)
- Agent: cwc-agent
- Env: cwc-env
- Resource: Attach memory store as written above

Then ask it a question about the previous session e.g.: "What features did they announce at the CMA talk? Give me the go link for my notes."

### 2c. Debug — inspect the store

**What this does:** lists the files/entries the agent wrote, and their full
edit history — so you can see *what* the agent chose to remember and how it
organized it.

#### Via CLI

```bash
ant beta:memory-stores:memories list --memory-store-id "$MEM"
ant beta:memory-stores:memory-versions list --memory-store-id "$MEM"
```

Grab a `memory_id` / `memory_version_id` from the list output and fetch a single entry (retrieve defaults to `--view full`, so `content` is populated):

```bash
# Replace the quoted placeholders with IDs from the list output
ant beta:memory-stores:memories retrieve \
  --memory-store-id "$MEM" --memory-id "<mem_...>"

ant beta:memory-stores:memory-versions retrieve \
  --memory-store-id "$MEM" --memory-version-id "<memver_...>"
```
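
To read every entry without copying IDs one by one, you can loop `retrieve`
over the list output. A sketch that uses `--format json` like the other
commands and matches the `mem_` prefix of memory IDs; `dump_memories` is a
hypothetical helper.

```bash
# Hypothetical helper: dump_memories <store-id>
dump_memories() {
  # Pick out the quoted "mem_..." IDs from the JSON.
  ant beta:memory-stores:memories list --memory-store-id "$1" --format json \
    | grep -oE '"mem_[^"]+"' | tr -d '"' | sort -u \
    | while read -r id; do
        # </dev/null stops the CLI from consuming the remaining IDs on stdin
        ant beta:memory-stores:memories retrieve \
          --memory-store-id "$1" --memory-id "$id" </dev/null
      done
}
```

Matching on the ID prefix avoids depending on the exact JSON layout of the
list response. Run it as `dump_memories "$MEM"`.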

To see everything the CLI can do with memory stores:

```bash
ant beta:memory-stores --help                   # store CRUD: create/retrieve/update/list/delete/archive
ant beta:memory-stores:memories --help          # individual memory entries
ant beta:memory-stores:memory-versions --help   # edit history
```

#### Via Console

Open **Memory Stores → `cwc-memory`** to browse the file tree and edit timeline.

> **Check-in:** Anything surprising about what Claude decided to write? Try
> changing the `prompt` in `MEM_RESOURCE` and rerunning §2b — does the file
> structure change?
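
Rerunning against the same store mixes old and new files, which makes the
effect of a prompt change hard to see. One option is a fresh store per prompt.
A sketch built from the commands in §2a and §2b; `try_prompt`, the store name
suffix, and the session title are hypothetical.

```bash
# Hypothetical helper: try_prompt <label> <prompt text> <event-json>
# Creates an empty store, attaches it to a new session with the given prompt,
# sends one event, and prints the store ID.
try_prompt() {
  local store resource session
  store=$(ant beta:memory-stores create --name "cwc-memory-$1" \
    --description "Prompt experiment: $1" --format json | jq -r .id)
  resource=$(jq -cn --arg id "$store" --arg steer "$2" \
    '{type: "memory_store", memory_store_id: $id, prompt: $steer, access: "read_write"}')
  session=$(ant beta:sessions create --agent "$AGENT" --environment-id "$ENV" \
    --title "Prompt test ($1)" --resource "$resource" --format json | jq -r .id)
  ant beta:sessions:events send --session-id "$session" --event "$3" >/dev/null
  echo "$store"
}
```

Call it twice with the same event and different prompts, wait for both
replies, then list each returned store and compare.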

---

## 3. Dreaming — consolidate past transcripts

**What this shows:** Dreaming is a batch job that reads an existing memory
store and past session transcripts, runs a model over them, and writes
distilled memories into a *new* memory store. It turns raw
conversation history into structured recall — the agent improves from its own
transcripts.

### 3a. Start a dream

**What this does:** `inputs` are what the dream reads from — here, the
existing memory store plus the historical and recent sessions. `instructions`
is the optional steering prompt — it shapes *how* the dream organizes what it
extracts. The dream runs asynchronously and produces a new memory store as
output.

#### Via CLI

```bash
DREAM=$(ant beta:dreams create \
  --model claude-opus-4-7 \
  --input "{\"type\":\"memory_store\",\"memory_store_id\":\"$MEM\"}" \
  --input "{\"type\":\"sessions\",\"session_ids\":[\"$HIST1\",\"$HIST2\",\"$HIST3\",\"$SES_C\",\"$SES_D\"]}" \
  --instructions "I am attending CwC, and I want to remember what I've learned." \
  --format json | jq -r .id)
echo "DREAM=$DREAM"
```
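
If you created the §2b sessions in Console, `$SES_C` and `$SES_D` are unset
and the command above sends empty strings as session IDs. A small sketch that
skips blanks when building the same `sessions` input; `sessions_input` is a
hypothetical helper, and it assumes IDs contain no characters that need JSON
escaping.

```bash
# Hypothetical helper: sessions_input <id>... (empty arguments are skipped)
sessions_input() {
  local ids="" id
  for id in "$@"; do
    [ -n "$id" ] || continue
    # Prepend a comma only when the list already has an entry.
    # Assumption: IDs need no JSON escaping.
    ids="$ids${ids:+,}\"$id\""
  done
  printf '{"type":"sessions","session_ids":[%s]}\n' "$ids"
}
```

Use it in place of the second input:
`--input "$(sessions_input "$HIST1" "$HIST2" "$HIST3" "$SES_C" "$SES_D")"`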

#### Via Console

1. Navigate to `https://platform.claude.com/workspaces/<workspace>/dreams`
2. Press **Dream** to create a dream. To get the session IDs as a comma-separated list to paste in:

```bash
echo "$HIST1,$HIST2,$HIST3,$SES_C,$SES_D"
```

Or, if you created the other sessions in Console, print only the historical IDs:

```bash
echo "$HIST1,$HIST2,$HIST3"
```

3. Toggle **Use custom instructions** and enter a steering prompt, for example: "I am attending CwC, and I want to remember what I've learned."

### 3b. Watch it run

#### Via Console

1. Navigate to `https://platform.claude.com/workspaces/<workspace>/dreams` to see live progress.
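
#### Via CLI

Because the dream runs asynchronously, a script can poll `retrieve` until it
stops running. A sketch only: the `status` field and its `pending`/`running`
values are assumptions, so check them against your own
`ant beta:dreams retrieve` output. `wait_for_dream` is a hypothetical helper.

```bash
# Hypothetical helper: wait_for_dream <dream-id> [poll-seconds] [max-polls]
# Prints the first status that is not in progress; returns 1 on timeout.
wait_for_dream() {
  local state tries=0
  while [ "$tries" -lt "${3:-120}" ]; do
    # Assumption: the response has a top-level "status" string.
    state=$(ant beta:dreams retrieve --dream-id "$1" --format json | jq -r .status)
    case "$state" in
      pending|running) sleep "${2:-15}" ;;   # assumed in-progress values
      *) echo "$state"; return 0 ;;
    esac
    tries=$((tries + 1))
  done
  echo "timed out waiting for $1" >&2
  return 1
}
```

Run `wait_for_dream "$DREAM"` and read the printed status before moving on:
"no longer running" can also mean the dream failed.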

### 3c. Get the output store and inspect it

**What this does:** the dream's `outputs` array contains the new memory store
it wrote. Once the dream has finished, pull that store's ID and list what was
written, then open it in Console to compare file organization against your
live `$MEM`.

#### Via CLI

```bash
MEM_OUT=$(ant beta:dreams retrieve --dream-id "$DREAM" --format json \
  | jq -r '.outputs[] | select(.type=="memory_store") | .memory_store_id')
echo "MEM_OUT=$MEM_OUT"

ant beta:memory-stores:memories list --memory-store-id "$MEM_OUT"
```
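
For a quick terminal view of how the file organization changed, you can
compare the file names in both stores. A sketch, assuming `list` accepts
`--format json` and that each entry carries a `path` field (check your own
output); `store_paths` and `compare_stores` are hypothetical helpers.

```bash
# Hypothetical helper: sorted file paths in a store.
# Assumption: entries have a "path" field somewhere in the JSON response.
store_paths() {
  ant beta:memory-stores:memories list --memory-store-id "$1" --format json \
    | jq -r '.. | objects | .path // empty' | sort -u
}

# Hypothetical helper: compare_stores <old-store-id> <new-store-id>
compare_stores() {
  local old new
  old=$(mktemp); new=$(mktemp)
  store_paths "$1" > "$old"
  store_paths "$2" > "$new"
  comm -23 "$old" "$new" | sed 's/^/- /'   # paths only in the old store
  comm -13 "$old" "$new" | sed 's/^/+ /'   # paths only in the new store
  rm -f "$old" "$new"
}
```

Run `compare_stores "$MEM" "$MEM_OUT"`. It compares names only; use Console
to see content changes inside files that kept their path.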

#### Via Console

1. Follow the link in the dream detail to see the changes the dream made (snapshotted comparison).
2. In **Memory Stores**, compare output memory stores against one another (live comparison).

> **Check-in:** How did Claude reorganize the files compared to the live
> store? Anything surprising? Try different `--instructions` and rerun.
> Then create more sessions with the memory store attached and run Dreaming
> over them. How does Dreaming modify the memory, and how does that change
> with different instructions?

### 3d. Swap the new store into the next session

**What this does:** memory stores attach at session-create time — there's no
in-place swap on a running session. So "replace" means: create the next
session pointing at `$MEM_OUT` instead of `$MEM`.

#### Via CLI

```bash
SES_E=$(ant beta:sessions create --agent "$AGENT" --environment-id "$ENV" \
  --title "Post-dreaming recall" \
  --resource "{\"type\":\"memory_store\",\"memory_store_id\":\"$MEM_OUT\"}" \
  --format json | jq -r .id)
echo "SES_E=$SES_E"

# Terminal 2: paste the SES_E=... line, then start the stream before sending
ant beta:sessions:events stream --session-id "$SES_E" --max-items -1 --format pretty

# Terminal 1: ask for the recap
ant beta:sessions:events send --session-id "$SES_E" \
  --event '{"type":"user.message","content":[{"type":"text","text":"Give me a recap: which sessions have I attended, what resources do I have links for, and what follow-ups did I flag?"}]}'
```
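
Since the store is chosen when a session is created, one way to handle
repeated swaps is to keep a "current store" pointer that session creation
reads. A minimal sketch; the `.current-mem` file, `use_store`, and
`new_session` are hypothetical and not part of the CLI or this repo.

```bash
# Hypothetical pointer file holding the ID of the store new sessions should use.
CURRENT_MEM_FILE="${CURRENT_MEM_FILE:-.current-mem}"

# use_store <store-id>: move the pointer (running sessions are unaffected)
use_store() {
  printf '%s\n' "$1" > "$CURRENT_MEM_FILE"
}

# new_session <title>: create a session on the current store, print its ID
new_session() {
  local store
  store=$(cat "$CURRENT_MEM_FILE") || return 1
  ant beta:sessions create --agent "$AGENT" --environment-id "$ENV" \
    --title "$1" \
    --resource "{\"type\":\"memory_store\",\"memory_store_id\":\"$store\"}" \
    --format json | jq -r .id
}
```

After each dream, `use_store "$MEM_OUT"` is the whole swap, and
`use_store "$MEM"` rolls it back.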

#### Via Console

Create a session as in §2b, but attach the dream's output store instead of `cwc-memory`.

**Talking point:** the agent now recalls facts from sessions it never
participated in — Dreaming consolidated the historical transcripts into the
store it's reading from. Goldfish → colleague.

### 3e. (Optional) Retire the old store

#### Via CLI

```bash
ant beta:memory-stores archive --memory-store-id "$MEM"
```
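
`$MEM_OUT` ends up empty if the dream had no output store when you queried
it, so in a script it may be worth checking for a replacement before
archiving. A small sketch; `retire_store` is a hypothetical helper.

```bash
# Hypothetical helper: retire_store <old-store-id> <replacement-store-id>
# Archives the old store only if a different, non-empty replacement ID is given.
retire_store() {
  if [ -z "${1:-}" ] || [ -z "${2:-}" ] || [ "$1" = "$2" ]; then
    echo "refusing to archive: need an old ID and a different replacement ID" >&2
    return 1
  fi
  ant beta:memory-stores archive --memory-store-id "$1"
}
```

Run it as `retire_store "$MEM" "$MEM_OUT"`.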

#### Via Console

1. Go to **Memory Stores**.
2. Open the three-dot menu on the old store (`cwc-memory`).
3. Select **Archive**.

---

## What you just built

```
        cheap, live  ◀────────────────────────────────▶  batch, distilled

        SESSION                MEMORY STORE            DREAMING
        isolated context,      persistent FS the        reads transcripts,
        nothing persists       agent reads/writes       writes a new store —
                               across sessions          consolidated recall
```

**Reach for a memory store** when the agent needs to carry state across
sessions right now. **Reach for Dreaming** when you want to reorganize a
memory store so the agent uses it more effectively, or when you have
additional transcripts you want the agent to learn from.

## Take it home

Point this at your own domain tonight: create a memory store, attach it to
your CMA agent, run Dreaming over your last week of sessions. Docs:

- Memory stores — https://platform.claude.com/docs/en/managed-agents/memory
- Dreaming — https://platform.claude.com/docs/en/managed-agents/dreaming
